# Individual Contributor License Agreement ("Agreement") v2.2

Thank you for your interest in the claude-code-playground project (the "Project"), owned and managed by Anthropic, PBC (the "Company"). To clarify the intellectual property license granted with Contributions from any person or entity, the Company must have on file a signed Contributor License Agreement ("CLA") from each Contributor, indicating agreement with the license terms below. This Agreement is for Your protection as a Contributor as well as the protection of the Company and its users. It does not change Your rights to use Your own Contributions for any other purpose.

You accept and agree to the following terms and conditions for Your Contributions (present and future) that You submit to the Company. In return, the Company shall not use Your Contributions in a way that is contrary to the public benefit or inconsistent with its bylaws in effect at the time of the Contribution. Except for the license granted herein to the Company and recipients of software distributed by the Company, You reserve all right, title, and interest in and to Your Contributions.

## 1. Definitions

"You" (or "Your") shall mean the copyright owner or legal entity authorized by the copyright owner that is making this Agreement with the Company. For legal entities, the entity making a Contribution and all other entities that control, are controlled by, or are under common control with that entity are considered to be a single Contributor. For the purposes of this definition, "control" means (i) the power, direct or indirect, to cause the direction or management of such entity, whether by contract or otherwise, or (ii) ownership of fifty percent (50%) or more of the outstanding shares, or (iii) beneficial ownership of such entity.

"Contribution" shall mean any original work of authorship, including any modifications or additions to an existing work, that is intentionally submitted by You to the Company for inclusion in, or documentation of, any of the products owned or managed by the Company (the "Work"). For the purposes of this definition, "submitted" means any form of electronic, verbal, or written communication sent to the Company or its representatives, including but not limited to communication on electronic mailing lists, source code control systems, and issue tracking systems that are managed by, or on behalf of, the Company for the purpose of discussing and improving the Work, but excluding communication that is conspicuously marked or otherwise designated in writing by You as "Not a Contribution."

## 2. Grant of Copyright License

Subject to the terms and conditions of this Agreement, You hereby grant to the Company and to recipients of software distributed by the Company a perpetual, worldwide, non-exclusive, no-charge, royalty-free, irrevocable copyright license to reproduce, prepare derivative works of, publicly display, publicly perform, sublicense, and distribute Your Contributions and such derivative works.

## 3. Grant of Patent License

Subject to the terms and conditions of this Agreement, You hereby grant to the Company and to recipients of software distributed by the Company a perpetual, worldwide, non-exclusive, no-charge, royalty-free, irrevocable (except as stated in this section) patent license to make, have made, use, offer to sell, sell, import, and otherwise transfer the Work, where such license applies only to those patent claims licensable by You that are necessarily infringed by Your Contribution(s) alone or by combination of Your Contribution(s) with the Work to which such Contribution(s) was submitted. If any entity institutes patent litigation against You or any other entity (including a cross-claim or counterclaim in a lawsuit) alleging that your Contribution, or the Work to which you have contributed, constitutes direct or contributory patent infringement, then any patent licenses granted to that entity under this Agreement for that Contribution or Work shall terminate as of the date such litigation is filed.

## 4. Legal Entitlement

You represent that You are legally entitled to grant the above license. If Your employer(s) has rights to intellectual property that You create that includes Your Contributions, You represent that You have received permission to make Contributions on behalf of that employer, that Your employer has waived such rights for Your Contributions to the Company, or that Your employer has executed a separate Corporate CLA with the Company.

## 5. Original Creation

You represent that each of Your Contributions is Your original creation (see section 7 for submissions on behalf of others). You represent that Your Contribution submissions include complete details of any third-party license or other restriction (including, but not limited to, related patents and trademarks) of which you are personally aware and which are associated with any part of Your Contributions.

## 6. Support and Warranties

You are not expected to provide support for Your Contributions, except to the extent You desire to provide support. You may provide support for free, for a fee, or not at all. Unless required by applicable law or agreed to in writing, You provide Your Contributions on an "AS IS" BASIS, WITHOUT WARRANTIES OR CONDITIONS OF ANY KIND, either express or implied, including, without limitation, any warranties or conditions of TITLE, NON-INFRINGEMENT, MERCHANTABILITY, or FITNESS FOR A PARTICULAR PURPOSE.

## 7. Third-Party Work

Should You wish to submit work that is not Your original creation, You may submit it to the Company separately from any Contribution, identifying the complete details of its source and of any license or other restriction (including, but not limited to, related patents, trademarks, and license agreements) of which You are personally aware, and conspicuously marking the work as "Submitted on behalf of a third-party: [named here]".

## 8. Notification

You agree to notify the Company of any facts or circumstances of which You become aware that would make these representations inaccurate in any respect.
