# Working in claude-code-playground

This repository will be made public. Treat every file as if it were already published.

- New entries start from `_template/README.md` and must satisfy every item in `_template/PREFLIGHT.md`. Put each entry in its own folder under the matching directory (see the directory map in `README.md`).
- Before committing, run the private repository's pre-flight scan and fix anything it reports.
- Refer only to publicly available models, and only by their public names. Never add internal codenames, go-links, internal hostnames, Slack links, internal document links, customer data or internal metrics.
- Keep entries self-contained: dependencies, lockfiles, scripts and instructions live inside the entry's folder. Do not add dependencies, package manifests or tooling at the repository root.
- Keep prose plain and concise. Entries are shared as-is; do not promise support or maintenance.
- Do not add attribution trailers or model identifiers to commit messages.
- To add an entry, open a pull request; a maintainer reviews it before it is merged. Never add a workflow, hook, script or scheduled task that publishes entries automatically.
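
The layout rules above (start from the template, one folder per entry, no package manifests at the root) can be sketched roughly as follows. This is a minimal sketch, not repository tooling: the helpers `new_entry` and `root_manifests` are hypothetical, and the list of manifest names is an assumption, since the rules do not enumerate them.

```python
import shutil
from pathlib import Path

# Assumption: an illustrative, incomplete set of manifest and lockfile names.
MANIFEST_NAMES = {
    "package.json",
    "package-lock.json",
    "requirements.txt",
    "pyproject.toml",
    "Cargo.toml",
    "go.mod",
}


def new_entry(repo: Path, directory: str, name: str) -> Path:
    """Hypothetical helper: create an entry folder seeded from the template."""
    parent = repo / directory
    # Assumption: the directory from the map in README.md already exists.
    if not parent.is_dir():
        raise FileNotFoundError(f"no such directory: {parent}")
    entry = parent / name
    entry.mkdir()  # Raises FileExistsError instead of reusing another entry's folder.
    shutil.copyfile(repo / "_template" / "README.md", entry / "README.md")
    return entry


def root_manifests(repo: Path) -> list[str]:
    """Hypothetical helper: list known manifest files at the repository root."""
    # Only the top level is checked; manifests inside an entry's folder are allowed.
    return sorted(
        path.name
        for path in repo.iterdir()
        if path.is_file() and path.name in MANIFEST_NAMES
    )
```

A check like this would run locally and stay out of the repository root. It does not replace `_template/PREFLIGHT.md` or the pre-flight scan, and it publishes nothing.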
