# Contributor Covenant Code of Conduct

## Our Pledge

We as members, contributors, and leaders pledge to make participation in our community a harassment-free experience for everyone, regardless of age, body size, visible or invisible disability, ethnicity, sex characteristics, gender identity and expression, level of experience, education, socio-economic status, nationality, personal appearance, race, caste, color, religion, or sexual identity and orientation.

We pledge to act and interact in ways that contribute to an open, welcoming, diverse, inclusive, and healthy community.

## Our Standards

Examples of behavior that contributes to a positive environment for our community include:

* Demonstrating empathy and kindness toward other people
* Being respectful of differing opinions, viewpoints, and experiences
* Giving and gracefully accepting constructive feedback
* Accepting responsibility and apologizing to those affected by our mistakes, and learning from the experience
* Focusing on what is best not just for us as individuals, but for the overall community

Examples of unacceptable behavior include:

* The use of sexualized language or imagery, and sexual attention or advances of any kind
* Trolling, insulting or derogatory comments, and personal or political attacks
* Public or private harassment
* Publishing others' private information, such as a physical or email address, without their explicit permission
* Other conduct which could reasonably be considered inappropriate in a professional setting

## Enforcement Responsibilities

Community leaders are responsible for clarifying and enforcing our standards of acceptable behavior and will take appropriate and fair corrective action in response to any behavior that they deem inappropriate, threatening, offensive, or harmful.

Community leaders have the right and responsibility to remove, edit, or reject comments, commits, code, wiki edits, issues, and other contributions that are not aligned to this Code of Conduct, and will communicate reasons for moderation decisions when appropriate.

## Scope

This Code of Conduct applies within all community spaces, and also applies when an individual is officially representing the community in public spaces. Examples of representing our community include using an official email address, posting via an official social media account, or acting as an appointed representative at an online or offline event.

## Enforcement

Instances of abusive, harassing, or otherwise unacceptable behavior may be reported to the community leaders responsible for enforcement (the maintainers listed in [CODEOWNERS](CODEOWNERS)) or to GitHub using its [content reporting tools](https://docs.github.com/en/communities/maintaining-your-safety-on-github/reporting-abuse-or-spam). All complaints will be reviewed and investigated promptly and fairly.

All community leaders are obligated to respect the privacy and security of the reporter of any incident.

## Enforcement Guidelines

Community leaders will follow these Community Impact Guidelines in determining the consequences for any action they deem in violation of this Code of Conduct:

### 1. Correction

**Community Impact**: Use of inappropriate language or other behavior deemed unprofessional or unwelcome in the community.

**Consequence**: A private, written warning from community leaders, providing clarity around the nature of the violation and an explanation of why the behavior was inappropriate. A public apology may be requested.

### 2. Warning

**Community Impact**: A violation through a single incident or series of actions.

**Consequence**: A warning with consequences for continued behavior. No interaction with the people involved, including unsolicited interaction with those enforcing the Code of Conduct, for a specified period of time. This includes avoiding interactions in community spaces as well as external channels like social media. Violating these terms may lead to a temporary or permanent ban.

### 3. Temporary Ban

**Community Impact**: A serious violation of community standards, including sustained inappropriate behavior.

**Consequence**: A temporary ban from any sort of interaction or public communication with the community for a specified period of time. No public or private interaction with the people involved, including unsolicited interaction with those enforcing the Code of Conduct, is allowed during this period. Violating these terms may lead to a permanent ban.

### 4. Permanent Ban

**Community Impact**: Demonstrating a pattern of violation of community standards, including sustained inappropriate behavior, harassment of an individual, or aggression toward or disparagement of classes of individuals.

**Consequence**: A permanent ban from any sort of public interaction within the community.

## Attribution

This Code of Conduct is adapted from the [Contributor Covenant][homepage], version 2.1, available at [https://www.contributor-covenant.org/version/2/1/code_of_conduct.html][v2.1].

Community Impact Guidelines were inspired by [Mozilla's code of conduct enforcement ladder][Mozilla CoC].

For answers to common questions about this Code of Conduct, see the FAQ at [https://www.contributor-covenant.org/faq][FAQ]. Translations are available at [https://www.contributor-covenant.org/translations][translations].

[homepage]: https://www.contributor-covenant.org
[v2.1]: https://www.contributor-covenant.org/version/2/1/code_of_conduct.html
[Mozilla CoC]: https://github.com/mozilla/diversity
[FAQ]: https://www.contributor-covenant.org/faq
[translations]: https://www.contributor-covenant.org/translations
