# Contributing

Thanks for your interest. We're not accepting outside contributions yet: this is a playground the Anthropic DevRel team shares as-is, and we don't have the capacity to review outside changes. Pull requests from outside Anthropic may be closed without review. If we do accept one, an automated check asks you to sign the Contributor License Agreement (CLA) first.

If something here inspired you, the best thing to do is build on it in your own repository.

Pull requests, including those from Anthropic staff, are checked by the CLA Assistant workflow, which asks each contributor to sign the [Contributor License Agreement](CLA.md). Everyone taking part in this project is expected to follow the [Code of Conduct](CODE_OF_CONDUCT.md).

## For Anthropic staff

New entries are added by Anthropic staff only, in the private source repository:

1. Copy [`_template/README.md`](_template/README.md) into a new folder under the right directory (see the directory map in the root [README](README.md)).
2. Work through every item in [`_template/PREFLIGHT.md`](_template/PREFLIGHT.md). If any item is not a clear yes, stop and ask before opening a pull request.
3. Run the private repository's pre-flight scan locally. That repository's CI runs the same scan, plus a secret scan, on every pull request.
4. Open a pull request using the pull request template.
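Step 1 can be sketched as the short script below. It is a minimal illustration, not repository tooling: the `new_entry` helper and its parameters are hypothetical, and only the `_template/README.md` path comes from the steps above.

```python
import shutil
from pathlib import Path


def new_entry(repo_root, parent, name):
    """Hypothetical helper: create parent/name and copy the README template into it."""
    root = Path(repo_root)
    dest = root / parent / name
    # Raises if the parent directory is missing or the entry folder already exists.
    dest.mkdir()
    shutil.copy(root / "_template" / "README.md", dest / "README.md")
    return dest
```

Calling `mkdir()` without `parents=True` or `exist_ok=True` is deliberate: a mistyped parent directory fails loudly instead of creating a new directory, and an existing entry is never overwritten.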

Publishing to the public repository is manual: a maintainer exports from a clean checkout of the private `main`, reviews the full diff, then commits and pushes by hand, following the internal instructions kept in the private repository. Do not add CI jobs, bots, webhooks, hooks or scheduled tasks that push to, or open pull requests against, the public repository.

Keep entries self-contained: each entry carries its own dependencies, instructions and licensing notes inside its folder, and does not add dependencies, package manifests or tooling at the repository root.
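One way to spot-check this rule is to list every changed path that falls outside the entry's folder. The following is a minimal sketch, assuming repository-relative paths with forward slashes; the `outside_entry` helper and the example paths are hypothetical, and it does not replace the pre-flight scan.

```python
from pathlib import PurePosixPath


def outside_entry(changed_paths, entry_dir):
    """Hypothetical helper: return the changed paths that are not under entry_dir."""
    entry = PurePosixPath(entry_dir)
    # Comparing path components avoids treating "demos/ab" as part of "demos/a".
    return [p for p in changed_paths if entry not in PurePosixPath(p).parents]


# Hypothetical paths, for illustration only.
changed = ["demos/my-entry/README.md", "demos/my-entry/package.json", "package.json"]
print(outside_entry(changed, "demos/my-entry"))  # ['package.json']
```

The input could come from `git diff --name-only main...HEAD`. Treat the result as a list to review by hand: a root-level package manifest breaks the rule, while other changes outside the folder may be intentional.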
