# claude-code-playground

A playground of Claude Code setups, skills and demos from Anthropic DevRel. The repository is maintained by the Anthropic DevRel team and is not accepting external contributions.

> **Please read before using anything here**
>
> - This is not an official Anthropic product. It is a playground: things the Anthropic DevRel team found useful or fun and wanted to share.
> - Entries are provided as-is, with no support and no guarantee they still work. The DevRel team maintains the repository, but examples may break as Claude Code, the Claude API and the models change.
> - We're not accepting outside contributions yet. Issues and pull requests from outside Anthropic may be closed without review. See [CONTRIBUTING.md](CONTRIBUTING.md).
> - Nothing here is best-practice canon. Treat it as "here is what we did", not "here is what you should do".

## What this is

A collection of things the DevRel team is excited to share:

- **How we actually set up Claude Code**: real hooks, `CLAUDE.md` files, `settings.json` examples and end-to-end personal workflows, with commentary on why.
- **Demos of what is possible**: the result plus the story of how it was made, rather than a template to fork.
- **Reusable skills** we use ourselves that are not part of the official plugin marketplace.
- **Launch demos**: demos shown at model launches, with the exact prompt and setup so you can try them yourself.

## Directory map

| Directory | What lives there |
| --- | --- |
| [`claude-code/hooks/`](claude-code/hooks/) | Hook examples, one folder per hook |
| [`claude-code/claude-md/`](claude-code/claude-md/) | Real `CLAUDE.md` files with commentary |
| [`claude-code/settings/`](claude-code/settings/) | `settings.json` examples |
| [`claude-code/workflows/`](claude-code/workflows/) | End-to-end personal setups, one folder per person or workflow |
| [`claude-code/mods/`](claude-code/mods/) | Mods: plugins that change what Claude Code does or draw their own UI, one folder per mod |
| [`skills/`](skills/) | Reusable skills that are not in the official marketplace |
| [`demos/`](demos/) | Art-of-the-possible demos, each with how it was built |
| [`launch-demos/`](launch-demos/) | Demos shown at model launches, with the exact prompt and setup |
| [`_template/`](_template/) | The entry template and pre-flight checklist every entry follows |

## How to use

Each entry is self-contained: open its folder and follow the "Run it" section of its README. Nothing is installed or configured at the repository root.
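
If you are skimming many entries, a small script can pull out just that section. This is a minimal sketch, not a tool shipped in this repo: `run_it_section` and the sample README are hypothetical, and it assumes the section is an ATX heading (`#` style) titled exactly "Run it" and that code fences use backticks.

```python
import re

FENCE = "`" * 3  # Assumption: code fences use backticks.
HEADING = re.compile(r"(#{1,6})\s+(.*)")


def run_it_section(readme_text):
    """Hypothetical helper: return the "Run it" body, or None if absent."""
    body, level, in_fence = [], None, False
    for line in readme_text.splitlines():
        if line.lstrip().startswith(FENCE):
            in_fence = not in_fence
        # A "# comment" inside a code fence is not a heading.
        match = None if in_fence else HEADING.match(line)
        if match and level is None:
            # Assumption: the heading text is exactly "Run it".
            if match.group(2).strip().lower() == "run it":
                level = len(match.group(1))
        elif match and len(match.group(1)) <= level:
            break  # The next heading at the same or higher level ends it.
        elif level is not None:
            body.append(line)
    return "\n".join(body).strip() if level is not None else None


# Hypothetical README content, for illustration only.
sample = "# Demo\n\n## Run it\n\nStart the script.\n\n## Limitations\n\nNone.\n"
print(run_it_section(sample))  # prints "Start the script."
```

To try it on a real entry, pass in the text of that entry's `README.md`. Subheadings under "Run it" are kept as part of the section.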

## Every entry explains how it was built

Each entry has its own `README.md`, based on [`_template/README.md`](_template/README.md), that covers what it shows, a demo, how it was built (which publicly available model, the prompts, what did not work), how to run it, and its limitations. Before an entry is added, it goes through the [pre-flight checklist](_template/PREFLIGHT.md).
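
One way to check an entry against the template is to compare section headings. This is a rough sketch, not part of the pre-flight checklist: it assumes sections are `##` headings, and the helper names, heading titles and sample text are hypothetical.

```python
FENCE = "`" * 3  # Assumption: code fences use backticks.


def h2_headings(markdown):
    """Hypothetical helper: list lowercased "##" headings outside code fences."""
    headings, in_fence = [], False
    for line in markdown.splitlines():
        if line.lstrip().startswith(FENCE):
            in_fence = not in_fence
        elif not in_fence and line.startswith("## "):
            # Assumption: each section is a level-2 heading.
            headings.append(line[3:].strip().lower())
    return headings


def missing_sections(template, entry):
    """Hypothetical helper: template headings the entry lacks, in order."""
    present = set(h2_headings(entry))
    return [h for h in h2_headings(template) if h not in present]


# Hypothetical heading titles; the real ones are in _template/README.md.
template = "## What it shows\n## How it was built\n## Run it\n## Limitations\n"
entry = "## What it shows\nA hook.\n## How it was built\n## Run it\n"
print(missing_sections(template, entry))  # prints ['limitations']
```

Reading the headings from the template text, rather than hard-coding them, keeps the check in step with the template. It only confirms that a heading exists, not that the section says anything useful.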

## Looking for something else?

| If you want | Go to |
| --- | --- |
| Agent Skills examples and the skills spec | [anthropics/skills](https://github.com/anthropics/skills) |
| Deployable starter apps to clone | [anthropics/claude-quickstarts](https://github.com/anthropics/claude-quickstarts) |
| Claude Agent SDK demo apps | [anthropics/claude-agent-sdk-demos](https://github.com/anthropics/claude-agent-sdk-demos) |
| API notebooks and tutorials | [anthropics/claude-cookbooks](https://github.com/anthropics/claude-cookbooks) |
| Installable Claude Code plugins | [anthropics/claude-plugins-official](https://github.com/anthropics/claude-plugins-official) |
| Documentation | [docs.claude.com](https://docs.claude.com) and the [Claude Code docs](https://docs.claude.com/en/docs/claude-code) |

## How this repo is published

Entries are staged in a private source repository, which is the source of truth, and exported to the public repository by hand. For each export, a maintainer starts from a clean, up-to-date checkout of the private `main`, reviews the full diff of the export against a checkout of the public repository, and commits and pushes the result themselves.

No CI job, bot, webhook or scheduled task ever publishes entries to the public repository; CI only runs checks. The only automation in the public repository is the CLA check and Dependabot, which keeps the pinned GitHub Actions current.
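
To illustrate the review step, here is a minimal read-only sketch that lists which files an export would add, remove or change. It is not the maintainers' tooling, and it gives a file-level summary rather than the full diff. The function names, directory names and sample files are hypothetical, and it assumes the export and the public checkout are two local directories.

```python
import tempfile
from pathlib import Path


def snapshot(root):
    """Hypothetical helper: map relative paths to bytes, skipping .git."""
    root = Path(root)
    return {
        path.relative_to(root).as_posix(): path.read_bytes()
        for path in root.rglob("*")
        if path.is_file() and ".git" not in path.relative_to(root).parts
    }


def summarize_export(export_dir, public_dir):
    """Hypothetical helper: compare two trees without modifying either."""
    new, old = snapshot(export_dir), snapshot(public_dir)
    return {
        "added": sorted(new.keys() - old.keys()),
        "removed": sorted(old.keys() - new.keys()),
        "changed": sorted(p for p in new.keys() & old.keys() if new[p] != old[p]),
    }


# Assumption: both trees are local directories; these samples are made up.
with tempfile.TemporaryDirectory() as tmp:
    export, public = Path(tmp, "export"), Path(tmp, "public")
    export.mkdir()
    public.mkdir()
    (export / "README.md").write_text("v2")
    (public / "README.md").write_text("v1")
    (export / "new.md").write_text("added")
    (public / "old.md").write_text("dropped")
    summary = summarize_export(export, public)

print(summary)
```

For the line-by-line view, `git diff --no-index` compares two paths on disk. The sketch deliberately stops at reporting, since committing and pushing stay with the maintainer.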

## Security

See [SECURITY.md](SECURITY.md).

## License

Licensed under the Apache License, Version 2.0. See [LICENSE](LICENSE). Individual entries may include third-party components under their own licenses; those are noted in the entry.

Claude and Anthropic are trademarks of Anthropic, PBC. Third-party names belong to their owners.
