# Security Policy

This repository contains sample code, demos and configuration examples that are provided as-is, without support. It is not an official Anthropic product.

## Reporting security issues

The security of our systems and user data is Anthropic's top priority. We appreciate the work of security researchers who act in good faith to identify and report potential vulnerabilities.

Our security program is managed on HackerOne, and we ask that you report any validated vulnerability through the HackerOne [submission form](https://hackerone.com/4f1f16ba-10d3-4d09-9ecc-c721aad90f24/embedded_submissions/new) rather than in a public issue.

Our Bug Bounty Program guidelines are on our [HackerOne program page](https://hackerone.com/anthropic).
